# Partial JSON Parser

Vendored from https://www.npmjs.com/package/partial-json-parser and updated to use TypeScript.

Local changes to `parser.ts`:

- Text that is malformed rather than merely truncated is not repaired. This covers an unknown word or character outside a string (including a backslash) and a closing bracket that does not match the innermost open one. `tokenize` and `unstrip` return `null` for such text, and `partialParse` then passes the original text to `JSON.parse`, which throws.
- A literal cut off by the end of the text, such as `nul` for `null`, is recognized using `LITERALS` and `isTruncatedLiteral` and then dropped. Any other unknown word is rejected.
- `generate` keeps adjacent scalars apart, so input such as `[12 3]` is not joined into `[123]` and `JSON.parse` still throws on it.
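
The three rules above can be illustrated with a minimal sketch. It is not the code in `parser.ts`: `WORDS`, `scan`, `close`, and `parseSketch` are hypothetical stand-ins, the regex-based scanner is an assumption, and numbers cut off mid-token (such as `1.`) are not handled.

```typescript
// Hypothetical sketch: all names and logic here are assumptions, not parser.ts.
const WORDS = ['true', 'false', 'null'];

// Splits text into tokens. Returns null if the text is malformed, not truncated.
function scan(text: string): string[] | null {
  const pattern = /[ \t\n\r]+|[{}[\]:,]|"(?:[^"\\]|\\[\s\S])*"|-?\d[\d.eE+-]*|[a-z]+/y;
  const tokens: string[] = [];
  let pos = 0;
  while (pos < text.length) {
    pattern.lastIndex = pos;
    const match = pattern.exec(text);
    // An unterminated string is dropped; any other unknown character is rejected.
    if (!match) return text[pos] === '"' ? tokens : null;
    const token = match[0];
    pos += token.length;
    if (/^[a-z]/.test(token) && !WORDS.includes(token)) {
      // Only a prefix of a literal at the very end of the text counts as truncated.
      const truncated = pos === text.length && WORDS.some((w) => w.startsWith(token));
      return truncated ? tokens : null;
    }
    if (token.trim() !== '') tokens.push(token);
  }
  return tokens;
}

// Appends the missing closing brackets. Returns null on a mismatched bracket.
function close(tokens: string[]): string[] | null {
  const open: string[] = [];
  for (const token of tokens) {
    if (token === '{') open.push('}');
    else if (token === '[') open.push(']');
    else if ((token === '}' || token === ']') && open.pop() !== token) return null;
  }
  const out = [...tokens];
  if (open[open.length - 1] === '}') {
    // Drop a trailing object key (with or without its colon) that has no value.
    const end = out[out.length - 1] === ':' ? out.length - 1 : out.length;
    const before = out[end - 2];
    if (out[end - 1].startsWith('"') && (before === '{' || before === ',')) out.length = end - 1;
  }
  if (open.length > 0 && out[out.length - 1] === ',') out.pop();
  return [...out, ...open.reverse()];
}

function parseSketch(text: string): unknown {
  const tokens = scan(text);
  const closed = tokens && close(tokens);
  // Joining with a space keeps adjacent scalars apart; null falls back to the original text.
  return JSON.parse(closed ? closed.join(' ') : text);
}

console.log(JSON.stringify(parseSketch('{"a": [1, nul'))); // {"a":[1]}
```

In this sketch `[1, foo`, `[1}`, and `[12 3]` all make `parseSketch` throw. Falling back to the original text means the error for rejected input comes from `JSON.parse` and describes the text the caller supplied.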
